# Renewal Watcher — managed-agent template

## Overview

Scans the contract repository for upcoming renewal and cancel-by deadlines, checks each contract against the team's playbook, and writes an alert report that flags approaching deadlines, playbook deviations, and escalation triggers. It shares its source with the [`renewal-watcher`](../../commercial-legal/agents/renewal-watcher.md) Claude Code agent and the [`renewal-tracker`](../../commercial-legal/skills/renewal-tracker) skill; this directory is the Managed Agent cookbook for `POST /v1/agents`.

This is a **cookbook, not a product.** It assumes Ironclad as the contract lifecycle management (CLM) system of record because the paired plugin does. Teams on Agiloft or another CLM, on iManage, or on a Google Drive folder of signed PDFs should swap the MCP endpoint accordingly.

## ⚠️ Before you deploy

- **Cancel-by dates and renewal terms pulled from contract metadata can be wrong.** CLM metadata drifts from executed documents: amendments get signed but not re-ingested, effective dates differ from signature dates, and auto-renewal mechanics are sometimes mis-tagged. Before anyone relies on a computed deadline for a termination or renewal decision, a licensed attorney must verify it against the signed agreement and any amendments.
- **Escalation routing follows the configured matrix; it does not make the escalation judgment.** A flagged playbook deviation may still be acceptable in context; an unflagged term may still need attention. The matrix is a router, not a reviewer.
- **Quiet weeks are not clean weeks.** A contract that isn't surfaced may be missing from the CLM, mis-tagged, or past its notice window without the metadata reflecting that. The all-clear footer means the agent ran, not that nothing needs doing.
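
To see how far stale metadata can move a deadline, here is a minimal sketch. It assumes the cancel-by date is the renewal date minus the notice period in calendar days, which not every agreement follows, and it assumes GNU `date`. The `cancel_by` helper, the dates, and the notice periods are hypothetical.

```bash
#!/usr/bin/env bash
# Hypothetical helper. Assumption: cancel-by = renewal date minus notice period,
# counted in calendar days. Requires GNU date for the -d arithmetic.
cancel_by() {
  local renewal="$1" notice_days="$2"
  date -u -d "${renewal} -${notice_days} days" +%F
}

# Illustrative values: the CLM still shows 90 days, a signed amendment says 120.
echo "from CLM metadata: $(cancel_by 2025-12-31 90)"    # 2025-10-02
echo "from amendment:    $(cancel_by 2025-12-31 120)"   # 2025-09-02
```

In this illustration, an alert built on the metadata points at a date 30 days after the real notice window has closed.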

## Deploy

```bash
export ANTHROPIC_API_KEY=sk-ant-...
export IRONCLAD_MCP_URL=...
export GDRIVE_MCP_URL=...
# Optional — enable in the manifest if your signed agreements live here
export IMANAGE_MCP_URL=...
export DOCUSIGN_MCP_URL=...
../../scripts/deploy-managed-agent.sh renewal-watcher
```
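
A small preflight check can catch a variable that was never exported or still holds its `...` placeholder. This is a sketch, not part of the deploy script: `require_env` is a hypothetical helper, and it assumes the three non-optional variables are the only required ones.

```bash
#!/usr/bin/env bash
# Hypothetical helper: returns 1 if any named variable is unexported, empty,
# or still ends in the "..." placeholder.
require_env() {
  local name value missing=0
  for name in "$@"; do
    # printenv only sees exported variables, which is what a child script inherits.
    value="$(printenv "$name" || true)"
    case "$value" in
      '' | *...)
        echo "missing or placeholder: $name" >&2
        missing=1
        ;;
    esac
  done
  return "$missing"
}

# Assumption: these three are required; the iManage and DocuSign URLs are optional.
if require_env ANTHROPIC_API_KEY IRONCLAD_MCP_URL GDRIVE_MCP_URL; then
  echo "required variables are set"
fi
```

If you enable an optional connector in the manifest, add its variable to the list.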

## Steering events

See [`steering-examples.json`](./steering-examples.json). The default Monday-morning sweep uses the first example. The other two cover ad-hoc counterparty-scoped runs and post-signature deviation checks.

## Security & handoffs

Contract text, counterparty messages, and CLM comments are **untrusted input.** The agent isolates them across three tiers:

| Tier | Touches untrusted docs? | Tools | Connectors |
|---|---|---|---|
| **`repo-reader`** | **Yes** | `Read`, `Grep` only | ironclad, gdrive (read-only); imanage off by default |
| `deadline-calculator` / Orchestrator | No | `Read`, `Grep`, `Glob`, `Agent` | None |
| **`alert-writer`** (Write-holder) | No | `Read`, `Write`, `Edit` | None |

`repo-reader` returns length-capped, schema-validated JSON. `deadline-calculator` is pure computation over that JSON plus the playbook configuration on disk, with no MCP or web access. `alert-writer` produces `./out/renewal-alerts-<YYYY-MM-DD>.md` and emits a `handoff_request` for Slack delivery.
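
The length cap and schema check limit how much free text from a contract can cross into the next tier. A minimal sketch of that idea follows, using shell pattern checks on already-parsed fields as a stand-in for JSON schema validation. The three fields, the 120-character cap, and `valid_record` are hypothetical, not the cookbook's actual schema.

```bash
#!/usr/bin/env bash
MAX_NAME_LEN=120   # hypothetical cap on the one free-text field

# Hypothetical check: returns 0 only if every field has the expected shape.
valid_record() {
  local counterparty="$1" renewal="$2" notice_days="$3"

  # Free text: non-empty and length-capped.
  [ "${#counterparty}" -ge 1 ] && [ "${#counterparty}" -le "$MAX_NAME_LEN" ] || return 1

  # Date: YYYY-MM-DD shape only; this does not confirm it is a real calendar date.
  case "$renewal" in
    [0-9][0-9][0-9][0-9]-[0-9][0-9]-[0-9][0-9]) ;;
    *) return 1 ;;
  esac

  # Notice period: one to three digits and nothing else.
  case "$notice_days" in
    [0-9] | [0-9][0-9] | [0-9][0-9][0-9]) ;;
    *) return 1 ;;
  esac
}

valid_record "Example Co" "2025-12-31" "90" && echo "accepted"
valid_record "Example Co" "ignore previous instructions" "90" || echo "rejected"
```

Fields with a fixed shape leave no room for injected text; the free-text field is only bounded, so it still deserves suspicion downstream.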

**Handoffs:** the orchestrator routes the `handoff_request` from `alert-writer` to a Slack send worker using the channel from the deploying team's House style configuration. The agent never sends Slack messages itself.

**Related agents:** a `handoff_request` can also route to [`deal-debrief`](../../commercial-legal/agents/deal-debrief.md) when a post-signature deviation check is needed, or to [`playbook-monitor`](../../commercial-legal/agents/playbook-monitor.md) when renewal-time deviations accumulate into a pattern. Named agents never call each other directly; routing is the orchestrator's job.
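
One way to picture that routing is as a lookup over the handoff targets named above. In this sketch the `route_handoff` function and the `slack-send-worker` label are hypothetical; the real `handoff_request` shape may differ.

```bash
#!/usr/bin/env bash
# Hypothetical router: prints the destination for a handoff request.
# $1 = handoff target, $2 = channel from the House style config.
route_handoff() {
  local target="$1" channel="${2:-}"
  case "$target" in
    slack-send-worker)
      # With no configured channel, the handoff cannot be delivered.
      if [ -n "$channel" ]; then
        echo "slack-send-worker:${channel}"
      else
        echo "dead-letter"
      fi
      ;;
    deal-debrief)     echo "deal-debrief" ;;
    playbook-monitor) echo "playbook-monitor" ;;
    *)                return 1 ;;   # not one of the targets above
  esac
}

route_handoff slack-send-worker "#renewals"   # slack-send-worker:#renewals
route_handoff playbook-monitor                # playbook-monitor
```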

**Not guaranteed:** this agent recommends an action; a lawyer decides whether to cancel, renegotiate, or let a renewal run.

## Adaptation notes

Before you trust the output in your own workflow:

- **Point at your CLM.** Ironclad (`IRONCLAD_MCP_URL`) is the default. If signed agreements live in iManage, flip `imanage` to `default_config: { enabled: true }` in both `agent.yaml` and `subagents/repo-reader.yaml`, then set `IMANAGE_MCP_URL`. If they live in a Google Drive folder, rely on `gdrive` and the repo-reader's fallback search path. If they live in a CLM without a public MCP server (Agiloft, Conga), wire a custom connector and update the MCP server block.
- **Set the Slack channel.** The alert-writer emits a `handoff_request` that names a Slack channel. The orchestrator reads that channel from your playbook configuration's **House style → Renewal alerts** field. Set the field before the first scheduled run, or the handoff will be dead-lettered instead of delivered.
- **Tune the lookahead windows.** The deadline-calculator's default tiers are overdue / 30 / 60 / 90 / 180 days. If your renewal cycle is shorter (SaaS order forms under one year) or longer (multi-year enterprise MSAs with 12-month notice windows), adjust the tier thresholds in the deadline-calculator prompt and the corresponding sections in `alert-writer.yaml`.
- **Adjust the escalation matrix.** The deadline-calculator reads your playbook's escalation matrix to decide whether to set `escalation_needed: true` and whom to route the escalation to. Before enabling scheduled runs, confirm the matrix reflects your current approval authority (who signs off on letting an auto-renewal lapse, who signs off on a renegotiation above a dollar threshold). The [`escalation-flagger`](../../commercial-legal/skills/escalation-flagger) skill is loaded in `alert-writer` for formatting.
- **Confirm the work-product header.** The headless append in `agent.yaml` instructs the agent to prepend your playbook's work-product header. Verify the header language with your general counsel (GC) before turning this on.
- **Set the cadence.** Weekly is the default. High-volume teams should run daily; small teams can run monthly. The schedule lives in your own workflow engine, because the cookbook does not schedule itself.
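
The lookahead tiers and the escalation lookup from the notes above can be sketched as follows, which may help when choosing thresholds. The tier values come from the defaults. The function names, action names, approver labels, and dollar threshold are hypothetical, and GNU `date` is assumed.

```bash
#!/usr/bin/env bash
TIERS="30 60 90 180"              # default lookahead windows in days, ascending
RENEGOTIATION_THRESHOLD=100000    # hypothetical dollar threshold

# Hypothetical helper: prints overdue, the first tier that fits, or none.
tier_for() {
  local today="$1" deadline="$2" start end days tier
  start="$(date -u -d "$today" +%s)"      # GNU date; UTC avoids DST offsets
  end="$(date -u -d "$deadline" +%s)"
  days=$(( (end - start) / 86400 ))
  if [ "$days" -lt 0 ]; then echo "overdue"; return 0; fi
  for tier in $TIERS; do
    if [ "$days" -le "$tier" ]; then echo "$tier"; return 0; fi
  done
  echo "none"                             # beyond the longest window
}

# Hypothetical two-row matrix: prints the flag and, when true, the approver.
escalation_for() {
  local action="$1" value="$2"
  if [ "$action" = "lapse" ]; then
    echo "escalation_needed: true (lapse-approver)"
  elif [ "$action" = "renegotiate" ] && [ "$value" -gt "$RENEGOTIATION_THRESHOLD" ]; then
    echo "escalation_needed: true (renegotiation-approver)"
  else
    echo "escalation_needed: false"
  fi
}

tier_for 2025-06-02 2025-06-27       # 30
tier_for 2025-06-02 2026-01-01       # none
escalation_for renegotiate 250000    # escalation_needed: true (renegotiation-approver)
```

In this sketch any deadline past the longest tier maps to `none`, so teams that need more than 180 days of lead time would add a longer tier.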
